# Financial Services Plugins

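Cowork plugins and Claude Managed Agent (CMA) templates for financial services. Each named agent ships two ways from one source: as a plugin under `plugins/agent-plugins/` and as a cookbook under `managed-agent-cookbooks/`.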

## Repository Structure

```
├── plugins/
│   ├── agent-plugins/               #   named agents — one self-contained plugin each
│   │   └── <slug>/
│   │       ├── .claude-plugin/plugin.json
│   │       ├── agents/<slug>.md     #   ← canonical system prompt (one source, two wrappers)
│   │       └── skills/              #   ← bundled copies, synced from vertical-plugins/
│   ├── vertical-plugins/            #   FSI verticals — skill sources, commands, MCPs
│   │   └── <vertical>/
│   │       ├── .claude-plugin/plugin.json
│   │       ├── commands/
│   │       ├── skills/
│   │       └── .mcp.json
│   └── partner-built/               #   partner plugins (LSEG, S&P Global)
├── managed-agent-cookbooks/         # CMA cookbooks (one dir per named agent)
│   └── <slug>/
│       ├── agent.yaml               #   system + skills → ../../plugins/agent-plugins/<slug>/...
│       ├── subagents/*.yaml         #   depth-1 leaf workers
│       ├── steering-examples.json
│       └── README.md                #   security tier + handoff notes
├── claude-for-msft-365-install/     # admin tooling for the Microsoft 365 add-in (separate from FSI plugins)
└── scripts/                         # deploy-managed-agent.sh, check.py, validate.py, orchestrate.py, sync-agent-skills.py, version_bump.py
```
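
The `../../` prefix in `agent.yaml` is what lets a cookbook reuse the plugin's files instead of copying them. A minimal sketch of that resolution, assuming references are relative to the directory holding the manifest; the `example-agent` slug, the target file, and `resolve_reference` are hypothetical.

```python
import posixpath


def resolve_reference(manifest_path: str, reference: str) -> str:
    """Hypothetical helper: resolve a reference found inside a manifest."""
    # Assumption: references are relative to the manifest's directory,
    # not to the repository root.
    base = posixpath.dirname(manifest_path)
    # normpath collapses the ".." segments into a repo-relative path.
    return posixpath.normpath(posixpath.join(base, reference))


# Hypothetical slug and target file, for illustration only.
manifest = "managed-agent-cookbooks/example-agent/agent.yaml"
reference = "../../plugins/agent-plugins/example-agent/agents/example-agent.md"
print(resolve_reference(manifest, reference))
# plugins/agent-plugins/example-agent/agents/example-agent.md
```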

Run `python3 scripts/check.py` before committing. It:

- lints every manifest
- verifies that all `system.file` / `skills.path` / `callable_agents.manifest` references resolve
- fails if any `agent-plugins/<slug>/skills/` copy has drifted from its `vertical-plugins/` source
- rejects non-ASCII bytes in a `.ps1` without a UTF-8 BOM

**Keep `.ps1` files pure ASCII.** Windows PowerShell 5.1 — still the default shell on managed Windows — decodes a BOM-less `.ps1` using the machine's ANSI code page, not UTF-8. An em dash or curly quote becomes mojibake that can contain a literal `"`, which terminates a string and makes the whole script fail to *parse*. Write `--`, not `—`. This is invisible on macOS and fatal on Windows; `check.py` gates it. **Edit skills in `vertical-plugins/`**, then run `python3 scripts/sync-agent-skills.py` to propagate into the agent bundles.
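
The `.ps1` failure can be reproduced without Windows by decoding UTF-8 bytes with an ANSI code page. A minimal sketch, assuming Windows-1252 (other locales use other code pages); `ps1_is_safe` is a hypothetical restatement of the ASCII-or-BOM rule, not the code in `check.py`.

```python
import codecs


def ps1_is_safe(data: bytes) -> bool:
    """Hypothetical helper: accept pure ASCII, or any bytes behind a UTF-8 BOM."""
    return data.startswith(codecs.BOM_UTF8) or data.isascii()


# An em dash (U+2014) is three bytes in UTF-8: E2 80 94.
raw = "\u2014".encode("utf-8")

# Assumption: the machine's ANSI code page is Windows-1252.
misread = raw.decode("cp1252")

# The last character is U+201D, a right double quotation mark.
print([hex(ord(char)) for char in misread])  # ['0xe2', '0x20ac', '0x201d']

print(ps1_is_safe(b"Write-Host 'a -- b'"))  # True
print(ps1_is_safe(raw))  # False
print(ps1_is_safe(codecs.BOM_UTF8 + raw))  # True
```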

`check.py` also self-installs a `pre-commit` hook (`git config core.hooksPath .githooks`; no Husky or Node required). The hook patch-bumps the `version` in a plugin's `.claude-plugin/plugin.json` so that a branch ends up exactly one patch ahead of `main`: it bumps once per branch, not once per commit. The bump matters because a plugin's `version` gates update delivery to users who already have it installed.

The `version-bump` GitHub Action enforces the same rule on PRs as a backstop. Bypass the hook for a single commit with `git commit --no-verify`. The bump logic lives in `scripts/version_bump.py`.
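
One way to get "bumped once, not per commit" is to derive the target version from `main` rather than from the branch. A minimal sketch, assuming plain `MAJOR.MINOR.PATCH` versions; `next_patch`, `bump_manifest`, and the sample manifest are hypothetical, and `scripts/version_bump.py` may differ.

```python
import json


def next_patch(main_version: str) -> str:
    """Hypothetical helper: return the version one patch ahead of main."""
    # Assumption: no pre-release or build suffix (e.g. no "-rc1").
    major, minor, patch = (int(part) for part in main_version.split("."))
    return f"{major}.{minor}.{patch + 1}"


def bump_manifest(manifest_text: str, main_version: str) -> str:
    """Hypothetical helper: rewrite the version field of a plugin.json body."""
    manifest = json.loads(manifest_text)
    # The branch's current version is ignored, so repeated runs agree.
    manifest["version"] = next_patch(main_version)
    return json.dumps(manifest, indent=2) + "\n"


# Hypothetical manifest as it stands on main.
original = '{"name": "example-plugin", "version": "1.2.3"}'
first_commit = bump_manifest(original, "1.2.3")
second_commit = bump_manifest(first_commit, "1.2.3")
print(json.loads(second_commit)["version"])  # 1.2.4
```

Because the result depends only on the version on `main`, running the bump on every commit is idempotent.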

## Key Files

- `marketplace.json`: Marketplace manifest - registers all plugins with source paths
- `plugin.json`: Plugin metadata - name, description, version, and component discovery settings
- `commands/*.md`: Slash commands invoked as `/plugin:command-name`
- `skills/*/SKILL.md`: Detailed knowledge and workflows for specific tasks
- `*.local.md`: User-specific configuration (gitignored)
- `mcp-categories.json`: Canonical MCP category definitions shared across plugins
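
To see how `plugin.json` and `commands/*.md` combine into `/plugin:command-name`, here is a minimal sketch, assuming the prefix is the manifest's `name` and the command name is the markdown file's stem. `slash_commands`, `example-plugin`, and the command files are hypothetical.

```python
import json
import tempfile
from pathlib import Path


def slash_commands(plugin_dir: Path) -> list:
    """Hypothetical helper: list the slash commands a plugin would expose."""
    manifest_path = plugin_dir / ".claude-plugin" / "plugin.json"
    name = json.loads(manifest_path.read_text(encoding="utf-8"))["name"]
    # Assumption: commands/<stem>.md is invoked as /<name>:<stem>.
    return sorted(f"/{name}:{md.stem}" for md in (plugin_dir / "commands").glob("*.md"))


# Build a throwaway plugin with the same layout (hypothetical contents).
with tempfile.TemporaryDirectory() as tmp:
    plugin = Path(tmp)
    (plugin / ".claude-plugin").mkdir()
    (plugin / "commands").mkdir()
    (plugin / ".claude-plugin" / "plugin.json").write_text('{"name": "example-plugin"}')
    (plugin / "commands" / "summarize.md").write_text("")
    (plugin / "commands" / "review.md").write_text("")
    commands = slash_commands(plugin)

print(commands)  # ['/example-plugin:review', '/example-plugin:summarize']
```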

## Development Workflow

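1. Edit markdown files directly - changes take effect immediately (after a skill edit, rerun `python3 scripts/sync-agent-skills.py` to update the agent bundles)
2. Test commands with the `/plugin:command-name` syntax
3. Test skills with a request that matches their trigger conditions - they are invoked automatically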
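
Once edits are tested, the sync and check scripts can be chained before a commit. A minimal sketch, assuming it runs from the repository root and that both scripts exit non-zero on failure; `preflight` is a hypothetical helper, not a script in this repo.

```python
import subprocess

# Sync first, so the drift check sees up-to-date agent bundles.
STEPS = [
    ["python3", "scripts/sync-agent-skills.py"],
    ["python3", "scripts/check.py"],
]


def preflight(run=subprocess.run) -> bool:
    """Hypothetical helper: run each step in order, stopping at the first failure."""
    for step in STEPS:
        # Assumption: a non-zero exit code signals failure.
        if run(step).returncode != 0:
            return False
    return True
```

Call `preflight()` from the repository root and commit only when it returns `True`.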
