# Claude for Financial Services

Reference agents, skills, and data connectors for the financial-services workflows we see most — investment banking, equity research, private equity, and wealth management.

Everything here is available **two ways from one source**: install it as a [Claude Cowork](https://claude.com/product/cowork) plugin, or deploy it through the [Claude Managed Agents API](https://docs.claude.com/en/api/managed-agents) behind your own workflow engine. Same system prompt, same skills — you choose where it runs.

> [!IMPORTANT]
> Nothing in this repository constitutes investment, legal, tax, or accounting advice. These agents draft analyst work product — models, memos, research notes, reconciliations — for review by a qualified professional. They do not make investment recommendations, execute transactions, bind risk, post to a ledger, or approve onboarding; every output is staged for human sign-off. You are responsible for verifying outputs and for compliance with the laws and regulations that apply to your firm.

What's in the repo:

- **[Agents](#agents)**: named, end-to-end workflow agents (Pitch Agent, Market Researcher, GL Reconciler, …). Each ships as a Cowork plugin **and** as a [Claude Managed Agent template](./managed-agent-cookbooks) you deploy via `/v1/agents`.
- **[Vertical plugins](#vertical-plugins)**: the underlying skills, slash commands, and data connectors, bundled by financial services industry (FSI) vertical. Install these on their own if you want `/comps`, `/dcf`, `/earnings`, and the connectors without a full agent.

## Agents

Each agent is named for the workflow it runs. Treat them as starting points: install the ones that match your work, then tune the prompts, skills, and connectors to the way your firm runs that workflow.

Each agent plugin is **self-contained** — it bundles the skills it uses, so installing the agent is all you need.

| Function | Agent | What it does |
|---|---|---|
| **Coverage & advisory** | **[Pitch Agent](./plugins/agent-plugins/pitch-agent)** | Comps, precedents, LBO → branded pitch deck, end to end |
| | **[Meeting Prep Agent](./plugins/agent-plugins/meeting-prep-agent)** | Briefing pack before every client meeting |
| **Research & modeling** | **[Market Researcher](./plugins/agent-plugins/market-researcher)** | Sector or theme → industry overview, competitive landscape, peer comps, ideas shortlist |
| | **[Earnings Reviewer](./plugins/agent-plugins/earnings-reviewer)** | Earnings call + filings → model update → note draft |
| | **[Model Builder](./plugins/agent-plugins/model-builder)** | DCF, LBO, 3-statement, comps — live in Excel |
| **Fund admin & finance ops** | **[Valuation Reviewer](./plugins/agent-plugins/valuation-reviewer)** | Ingests GP packages, runs valuation template, stages LP reporting |
| | **[GL Reconciler](./plugins/agent-plugins/gl-reconciler)** | Finds breaks, traces root cause, routes for sign-off |
| | **[Month-End Closer](./plugins/agent-plugins/month-end-closer)** | Accruals, roll-forwards, variance commentary |
| | **[Statement Auditor](./plugins/agent-plugins/statement-auditor)** | Audits LP statements before distribution |
| **Operations & onboarding** | **[KYC Screener](./plugins/agent-plugins/kyc-screener)** | Parses onboarding docs, runs the rules engine, flags gaps |

For Managed Agent deployment — `agent.yaml`, leaf-worker subagents, steering-event examples, and per-agent security notes — see **[managed-agent-cookbooks/](./managed-agent-cookbooks)**.

## Repository Layout

```
plugins/
  agent-plugins/               # Named agents — one self-contained plugin each
  vertical-plugins/            # Skill + command bundles by FSI vertical, plus MCP connectors
  partner-built/               # Partner-authored plugins (LSEG, S&P Global)
managed-agent-cookbooks/       # Claude Managed Agent cookbooks — one dir per agent
claude-for-financial-advisors/ # Plugin for advisor workflows
claude-for-msft-365-install/   # Admin tooling to provision the Claude Microsoft 365 add-in
scripts/                       # deploy-managed-agent.sh · check.py · validate.py · orchestrate.py · sync-agent-skills.py
```

## Getting Started

### Cowork

In Cowork, open **Settings → Plugins → Add plugin** and either:

- **Paste this repo URL** — `https://github.com/anthropics/financial-services` — then pick the agents and verticals you want from the marketplace list, or
- **Upload a zip** — zip any directory under `plugins/` (e.g. `plugins/agent-plugins/pitch-agent/`) and drop it in.
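
For the zip route, here is a minimal sketch of packaging one plugin from the repo root. The helper name `package_plugin` is hypothetical, and it assumes the `zip` CLI is installed.

```bash
# package_plugin is a hypothetical helper, not a script in this repo.
package_plugin() {
  local dir="${1%/}"   # drop a trailing slash, if any
  local name out
  [ -d "$dir" ] || { echo "not a directory: $dir" >&2; return 1; }
  name="$(basename "$dir")"
  out="$PWD/$name.zip"
  rm -f "$out"         # start fresh so zip does not update a stale archive
  # Zip the plugin directory from its parent directory.
  # Recursing also picks up dotfiles.
  (cd "$(dirname "$dir")" && zip -qr "$out" "$name") && echo "$out"
}

# Usage: package_plugin plugins/agent-plugins/pitch-agent/
```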

### Claude Code

```bash
# Add the marketplace
claude plugin marketplace add anthropics/financial-services

# Core skills + connectors (install first)
claude plugin install financial-analysis@claude-for-financial-services

# Named agents — pick the ones you want
claude plugin install pitch-agent@claude-for-financial-services
claude plugin install gl-reconciler@claude-for-financial-services
claude plugin install market-researcher@claude-for-financial-services

# Vertical skill bundles
claude plugin install investment-banking@claude-for-financial-services
claude plugin install equity-research@claude-for-financial-services
```

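Once installed, agents appear in Cowork dispatch, skills fire automatically when relevant, and the slash commands from the plugins you installed are available in your session (`/comps`, `/dcf`, `/earnings`, …). `/ic-memo` and the other private equity commands come from the **private-equity** plugin.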
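
If you set up several machines, the install order (core plugin first, everything else after) can be scripted. This is a sketch, assuming the marketplace has already been added; `install_plugins` is a hypothetical helper name.

```bash
MARKETPLACE="claude-for-financial-services"

# install_plugins is a hypothetical helper: it always installs the core
# plugin first, then each plugin named on the command line, in order.
install_plugins() {
  local name
  for name in financial-analysis "$@"; do
    # Stop at the first command that returns non-zero.
    claude plugin install "${name}@${MARKETPLACE}" || return 1
  done
}

# Usage: install_plugins pitch-agent investment-banking
```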

### Claude Managed Agents

```bash
export ANTHROPIC_API_KEY=sk-ant-...
scripts/deploy-managed-agent.sh gl-reconciler
```
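
To deploy more than one agent, a small wrapper can validate its inputs before anything is uploaded. A minimal sketch, run from the repo root, where each slug matches a directory under `managed-agent-cookbooks/`; `deploy_agents` is a hypothetical name.

```bash
# deploy_agents is a hypothetical wrapper around the repo's deploy script.
deploy_agents() {
  local slug
  if [ -z "${ANTHROPIC_API_KEY:-}" ]; then
    echo "ANTHROPIC_API_KEY is not set" >&2
    return 1
  fi
  # Check every slug first so a typo does not leave a partial deployment.
  for slug in "$@"; do
    [ -d "managed-agent-cookbooks/$slug" ] || { echo "no cookbook for: $slug" >&2; return 1; }
  done
  for slug in "$@"; do
    # Stop at the first run that returns non-zero.
    scripts/deploy-managed-agent.sh "$slug" || return 1
  done
}

# Usage: deploy_agents gl-reconciler month-end-closer
```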

Each template under [`managed-agent-cookbooks/`](./managed-agent-cookbooks) references the same system prompt and skills as its plugin counterpart. The deploy script resolves file references, uploads skills, creates leaf-worker subagents, and POSTs the orchestrator to `/v1/agents`. See [`scripts/orchestrate.py`](./scripts/orchestrate.py) for a reference event loop that routes `handoff_request` events between agents via your own orchestration layer.

> **Research Preview:** subagent delegation (`callable_agents`) is a preview capability. See per-agent READMEs for security and handoff guidance.

## How It Fits Together

| | What it is | Where it lives |
|---|---|---|
| **Agents** | Self-contained plugins that each own a workflow end to end: a system prompt plus the skills it uses. Cowork and the Managed Agent wrapper both reference the same directory. | `plugins/agent-plugins/<slug>/` |
| **Skills** | Domain expertise, conventions, and step-by-step methods Claude draws on automatically when relevant. Authored once in the verticals; each agent bundles a synced copy of the ones it needs. | `plugins/vertical-plugins/<vertical>/skills/` (source) · `plugins/agent-plugins/<slug>/skills/` (bundled) |
| **Commands** | Slash actions you trigger explicitly (`/comps`, `/earnings`, `/ic-memo`). | `plugins/vertical-plugins/<vertical>/commands/` |
| **Connectors** | [MCP servers](https://modelcontextprotocol.io/) that wire Claude to your data — terminals, research platforms, document stores. | `plugins/vertical-plugins/financial-analysis/.mcp.json` |
| **Managed-agent wrappers** | `agent.yaml` + depth-1 subagents + steering examples for headless deployment. | `managed-agent-cookbooks/<slug>/` |

Everything is file-based (Markdown, JSON, and YAML), with no build step.
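
Because skills are plain files, you can trace an agent's bundled copies back to their vertical source with standard tools. A minimal sketch, assuming each skill is a directory with the same name in both locations; `skill_status` is a hypothetical helper, and `scripts/check.py` remains the real drift check.

```bash
# skill_status is a hypothetical helper. Run it from the repo root.
skill_status() {
  local bundled name src found
  for bundled in "plugins/agent-plugins/$1/skills"/*/; do
    [ -d "$bundled" ] || continue   # skip the literal pattern if nothing matched
    name="$(basename "$bundled")"
    found=no
    # Assumption: the source skill directory has the same name as the copy.
    for src in plugins/vertical-plugins/*/skills/"$name"; do
      [ -d "$src" ] || continue
      found=yes
      if diff -rq "$src" "$bundled" >/dev/null; then
        echo "$name: in sync with $src"
      else
        echo "$name: differs from $src"
      fi
    done
    [ "$found" = yes ] || echo "$name: no vertical source found"
  done
}

# Usage: skill_status pitch-agent
```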

## Vertical Plugins

Start with **financial-analysis** — it carries the shared modeling skills and all data connectors. Add verticals for the workflows you need.

| Plugin | What it adds |
|---|---|
| **[financial-analysis](./plugins/vertical-plugins/financial-analysis)** *(core)* | Comps, DCF, LBO, 3-statement, deck QC, Excel audit. All 11 data connectors. |
| **[investment-banking](./plugins/vertical-plugins/investment-banking)** | CIMs, teasers, process letters, buyer lists, merger models, deal tracking. |
| **[equity-research](./plugins/vertical-plugins/equity-research)** | Earnings notes, initiations, model updates, thesis and catalyst tracking. |
| **[private-equity](./plugins/vertical-plugins/private-equity)** | Sourcing, screening, diligence checklists, IC memos, portfolio monitoring. |
| **[fund-admin](./plugins/vertical-plugins/fund-admin)** | GL recon, break tracing, accruals, roll-forwards, variance commentary, NAV tie-out. |
| **[operations](./plugins/vertical-plugins/operations)** | KYC document parsing and rules-grid evaluation. |
| **[claude-for-financial-advisors](./claude-for-financial-advisors)** | Advisor workflows: meeting prep and follow-up, compliance pre-check, prospect intake, rebalance review, alts and estate briefs, on live data from the advisor's CRM, portfolio, planning, and estate platforms. |
| **[lseg](./plugins/partner-built/lseg)** *(partner)* | Bond RV, swap curves, FX carry, options vol, macro-rates monitoring on LSEG data. |
| **[sp-global](./plugins/partner-built/spglobal)** *(partner)* | Tear sheets, earnings previews, funding digests on S&P Capital IQ. |

## MCP Integrations

The connectors below are defined once in the **financial-analysis** core plugin and shared with the other plugins.

| Provider | URL |
|---|---|
| [Daloopa](https://www.daloopa.com/) | `https://mcp.daloopa.com/server/mcp` |
| [Morningstar](https://www.morningstar.com/) | `https://mcp.morningstar.com/mcp` |
| [S&P Global](https://www.spglobal.com/) | `https://kfinance.kensho.com/integrations/mcp` |
| [FactSet](https://www.factset.com/) | `https://mcp.factset.com/mcp` |
| [Moody's](https://www.moodys.com/) | `https://api.moodys.com/genai-ready-data/m1/mcp` |
| [MT Newswires](https://www.mtnewswires.com/) | `https://vast-mcp.blueskyapi.com/mtnewswires` |
| [Aiera](https://www.aiera.com/) | `https://mcp-pub.aiera.com` |
| [LSEG](https://www.lseg.com/) | `https://api.analytics.lseg.com/lfa/mcp` |
| [PitchBook](https://pitchbook.com/) | `https://premium.mcp.pitchbook.com/mcp` |
| [Chronograph](https://www.chronograph.pe/) | `https://ai.chronograph.pe/mcp` |
| [Egnyte](https://www.egnyte.com/) | `https://mcp-server.egnyte.com/mcp` |
| [Box](https://www.box.com/home) | `https://mcp.box.com` |

> MCP access may require a subscription or API key from the provider.
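
As a rough picture of how these URLs map to configuration, the sketch below writes a small file in Claude Code's `mcpServers` format. The server keys, the `http` transport, the `internal-research` entry with its URL and token variable, and the `write_mcp_example` name are all assumptions; compare against the shipped `.mcp.json` and each provider's authentication docs before using it.

```bash
# write_mcp_example is a hypothetical helper: it writes a sample config to $1.
# Assumptions: the server keys and "http" transport are illustrative, and the
# internal-research entry (URL, header, token variable) is a placeholder.
# The quoted heredoc keeps ${INTERNAL_MCP_TOKEN} literal, so no secret is written.
write_mcp_example() {
  cat > "$1" <<'EOF'
{
  "mcpServers": {
    "daloopa": { "type": "http", "url": "https://mcp.daloopa.com/server/mcp" },
    "factset": { "type": "http", "url": "https://mcp.factset.com/mcp" },
    "internal-research": {
      "type": "http",
      "url": "https://mcp.internal.example.com/mcp",
      "headers": { "Authorization": "Bearer ${INTERNAL_MCP_TOKEN}" }
    }
  }
}
EOF
}

# Usage: write_mcp_example mcp.example.json
```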

## Claude for Microsoft 365 — Install Tooling

If your firm runs Claude inside Excel, PowerPoint, Word, and Outlook via the Microsoft 365 add-in, [`claude-for-msft-365-install/`](./claude-for-msft-365-install) is the admin tooling to provision it against **your own cloud** — Vertex AI, Bedrock, or an internal LLM gateway — instead of Anthropic's API.

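It's a Claude Code plugin (not a Cowork plugin) that walks an IT admin through generating the customized add-in manifest, granting Azure admin consent, and writing per-user routing config via Microsoft Graph. Install it from your shell, then run the setup command inside a Claude Code session:

```bash
# In your shell (with the marketplace already added)
claude plugin install claude-for-msft-365-install@claude-for-financial-services

# Then, inside a Claude Code session (a slash command, not a shell command):
# /claude-for-msft-365-install:setup
```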

This tooling is separate from the agents and vertical plugins above: it gets the add-in deployed in a tenant, and the agents and skills here then run inside it.

## Making It Yours

These are reference templates — they get better when you tune them to how your firm works.

- **Swap connectors** — point `.mcp.json` at your data providers and internal systems.
- **Add firm context** — drop your terminology, processes, and formatting standards into skill files.
- **Bring your templates** — `/ppt-template` teaches Claude your branded PowerPoint layouts.
- **Adjust agent scope** — edit `agents/<slug>.md` to match how your team actually runs the workflow.
- **Add your own** — copy the structure for workflows we haven't covered.
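
One way to copy the structure is to clone the closest existing agent and rename it. A minimal sketch, assuming the `agents/<slug>.md` and `managed-agent-cookbooks/<slug>/` layout described in this README; `clone_agent` and the `fee-reviewer` slug are hypothetical.

```bash
# clone_agent is a hypothetical helper. Run it from the repo root.
clone_agent() {
  local from="$1" to="$2" root
  # Validate both trees before copying anything.
  for root in plugins/agent-plugins managed-agent-cookbooks; do
    [ -d "$root/$from" ] || { echo "missing: $root/$from" >&2; return 1; }
    [ ! -e "$root/$to" ] || { echo "already exists: $root/$to" >&2; return 1; }
  done
  cp -R "plugins/agent-plugins/$from" "plugins/agent-plugins/$to" || return 1
  cp -R "managed-agent-cookbooks/$from" "managed-agent-cookbooks/$to" || return 1
  # Assumption: the system prompt file is named after the slug.
  mv "plugins/agent-plugins/$to/agents/$from.md" "plugins/agent-plugins/$to/agents/$to.md" || return 1
  # List copied files that still mention the old slug and need a manual edit.
  grep -rlF -- "$from" "plugins/agent-plugins/$to" "managed-agent-cookbooks/$to" || true
}

# Usage ("fee-reviewer" is a hypothetical slug):
#   clone_agent gl-reconciler fee-reviewer
```

The helper reports leftover references rather than rewriting them, since manifests and prompts usually need a human edit.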

## Skill & Command Reference

<details>
<summary><b>financial-analysis</b> — core modeling, Excel, deck QC</summary>

| Skill | Command | Description |
|---|---|---|
| comps-analysis | `/comps` | Comparable company analysis with trading multiples |
| dcf-model | `/dcf` | DCF valuation with WACC and sensitivity analysis |
| lbo-model | `/lbo` | Leveraged buyout model |
| 3-statement-model | `/3-statement-model` | Populate 3-statement financial model templates |
| audit-xls | `/debug-model` | Excel model audit — formula tracing, hardcode detection, balance checks |
| clean-data-xls | — | Normalize and clean tabular data in Excel |
| deck-refresh | — | Re-link and refresh embedded charts/tables across a deck |
| competitive-analysis | `/competitive-analysis` | Competitive landscape and market positioning |
| ib-check-deck | — | QC presentations for errors and consistency |
| pptx-author | — | Produce a `.pptx` file headlessly (Managed Agent mode) |
| xlsx-author | — | Produce a `.xlsx` file headlessly (Managed Agent mode) |
| ppt-template-creator | `/ppt-template` | Create reusable PPT template skills |
| skill-creator | — | Guide for creating new skills |

</details>

<details>
<summary><b>investment-banking</b> — deal materials and execution</summary>

| Skill | Command | Description |
|---|---|---|
| strip-profile | `/one-pager` | One-page company profiles for pitch books |
| pitch-deck | — | Populate pitch deck templates with data |
| datapack-builder | — | Build data packs from CIMs and filings |
| cim-builder | `/cim` | Draft Confidential Information Memorandums |
| teaser | `/teaser` | Anonymous one-page company teasers |
| buyer-list | `/buyer-list` | Strategic and financial buyer universe |
| merger-model | `/merger-model` | Accretion/dilution M&A analysis |
| process-letter | `/process-letter` | Bid instructions and process correspondence |
| deal-tracker | `/deal-tracker` | Track live deals, milestones, and action items |

</details>

<details>
<summary><b>equity-research</b> — coverage and publishing</summary>

| Skill | Command | Description |
|---|---|---|
| earnings-analysis | `/earnings` | Post-earnings quarterly update reports |
| earnings-preview | `/earnings-preview` | Pre-earnings scenario analysis and key metrics |
| initiating-coverage | `/initiate` | Institutional-quality initiation reports |
| model-update | `/model-update` | Update financial models with new data |
| morning-note | `/morning-note` | Morning meeting notes and trade ideas |
| sector-overview | `/sector` | Industry landscape and thematic reports |
| thesis-tracker | `/thesis` | Maintain and update investment theses |
| catalyst-calendar | `/catalysts` | Track upcoming catalysts across coverage |
| idea-generation | `/screen` | Stock screening and idea sourcing |

</details>

<details>
<summary><b>private-equity</b> — sourcing through portfolio ops</summary>

| Skill | Command | Description |
|---|---|---|
| deal-sourcing | `/source` | Discover companies, check CRM, draft founder outreach |
| deal-screening | `/screen-deal` | Quick pass/fail on inbound CIMs and teasers |
| dd-checklist | `/dd-checklist` | Diligence checklists by workstream |
| dd-meeting-prep | `/dd-prep` | Prep for management presentations and expert calls |
| unit-economics | `/unit-economics` | ARR cohorts, LTV/CAC, net retention, revenue quality |
| returns-analysis | `/returns` | IRR/MOIC sensitivity tables |
| ic-memo | `/ic-memo` | Investment committee memo drafting |
| portfolio-monitoring | `/portfolio` | Track portfolio company KPIs and variances |
| value-creation-plan | `/value-creation` | Post-close 100-day plans and EBITDA bridges |
| ai-readiness | `/ai-readiness` | Assess a portfolio company's AI readiness |

</details>

## Contributing

Agents, skills, and configs are plain Markdown, JSON, and YAML. Fork, edit, and open a PR. For new content:

- New skill → add it under `plugins/vertical-plugins/<vertical>/skills/`, then run `python3 scripts/sync-agent-skills.py` to propagate it to any agent that bundles it.
- New agent → add `plugins/agent-plugins/<slug>/` (with `agents/<slug>.md` + `skills/`) and a matching `managed-agent-cookbooks/<slug>/`.
- Run `python3 scripts/check.py` before pushing — it lints every manifest, verifies all cross-file references resolve, and fails if any bundled skill has drifted from its vertical source.
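
The new-skill steps above can be sketched as a single function. It assumes each skill is a directory holding a `SKILL.md` with `name` and `description` frontmatter; `new_skill` and the `fee-check` example are hypothetical, so match an existing skill in the same vertical if the layout differs.

```bash
# new_skill is a hypothetical helper: new_skill <vertical> <name> <description>
new_skill() {
  local dir="plugins/vertical-plugins/$1/skills/$2"
  [ -d "plugins/vertical-plugins/$1" ] || { echo "unknown vertical: $1" >&2; return 1; }
  [ ! -e "$dir" ] || { echo "already exists: $dir" >&2; return 1; }
  mkdir -p "$dir"
  # Assumption: SKILL.md with name/description frontmatter. The description
  # is double-quoted YAML, so avoid double quotes and backslashes in it.
  cat > "$dir/SKILL.md" <<EOF
---
name: $2
description: "$3"
---

# $2
EOF
  # Propagate to bundling agents, then lint; skip the check if the sync fails.
  python3 scripts/sync-agent-skills.py && python3 scripts/check.py
}

# Usage ("fee-check" is a hypothetical skill):
#   new_skill fund-admin fee-check "Recompute management fees for review"
```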

## License

[Apache License 2.0](./LICENSE)
